# Retrieval Augmented Generation with Claude

Learn how to give Claude domain-specific knowledge using Retrieval Augmented Generation (RAG), which retrieves relevant documents at query time and passes them to the model as context.
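
As a quick orientation, here is a minimal sketch of the retrieve-then-prompt pattern behind RAG. It is not the notebook's implementation: the function names (`tokenize`, `retrieve`, `build_prompt`), the sample documents, and the prompt wording are all hypothetical, and simple keyword overlap stands in for whatever retrieval method `guide.ipynb` uses.

```python
import re


def tokenize(text: str) -> set[str]:
    """Hypothetical helper: return the set of lowercase alphanumeric words."""
    return set(re.findall(r"[a-z0-9]+", text.lower()))


def retrieve(query: str, documents: list[str], k: int = 2) -> list[str]:
    """Hypothetical retriever: return the k documents sharing the most words with the query."""
    # Assumption: keyword overlap is a stand-in for a real retrieval method.
    query_terms = tokenize(query)
    ranked = sorted(
        documents,
        key=lambda doc: len(query_terms & tokenize(doc)),
        reverse=True,
    )
    return ranked[:k]


def build_prompt(query: str, passages: list[str]) -> str:
    """Hypothetical prompt format: retrieved passages first, then the question."""
    context = "\n".join(f"<document>{p}</document>" for p in passages)
    return f"Answer using only these documents:\n{context}\n\nQuestion: {query}"


# Made-up documents, for illustration only.
documents = [
    "Refunds are issued within 14 days of purchase.",
    "Support is available on weekdays.",
    "Shipping takes five business days.",
]
query = "When are refunds issued?"
prompt = build_prompt(query, retrieve(query, documents, k=1))
print(prompt)  # In a full pipeline, this prompt would be sent to Claude.
```

Keeping retrieval separate from prompt construction means the retriever can be replaced (for example, with embedding-based search) without changing the rest of the pipeline.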

## Contents

- `guide.ipynb`: Main tutorial notebook
- `data/`: Data files for examples and testing
- `evaluation/`: Evaluation scripts using Promptfoo

For evaluation instructions, see `evaluation/README.md`.
