# Evaluations with Promptfoo

### Prerequisites
To use Promptfoo, you need Node.js and npm installed on your system. For installation instructions, follow [this guide](https://docs.npmjs.com/downloading-and-installing-node-js-and-npm).
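
As a quick sanity check, here is a minimal sketch that reports which of these tools are missing from your `PATH`. It assumes the executables use their standard names (`node`, `npm`, `npx`); `missing_tools` is a hypothetical helper, not part of this repository.

```python
import shutil


def missing_tools(tools=("node", "npm", "npx")):
    """Hypothetical helper: return the executables that are not found on PATH."""
    return [tool for tool in tools if shutil.which(tool) is None]


if __name__ == "__main__":
    missing = missing_tools()
    print("Missing: " + ", ".join(missing) if missing else "All tools found")
```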

You can install Promptfoo with npm or run it directly with npx. This guide uses npx.

*Note: For this example you do not need to run `npx promptfoo@latest init`, because there is already an initialized `promptfooconfig.yaml` file in this directory.*

See the official docs [here](https://www.promptfoo.dev/docs/getting-started).


### Getting Started
The evaluation is orchestrated by the `promptfooconfig*.yaml` files. We split the evaluation logic between `promptfooconfig_retrieval.yaml`, which evaluates the retrieval system, and `promptfooconfig_end_to_end.yaml`, which evaluates end-to-end performance. Each file defines the sections described below.
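
For orientation, here is a rough skeleton of what a retrieval config might look like. It is a sketch rather than the contents of `promptfooconfig_retrieval.yaml`: the provider file name `my_retrieval_provider.py` is hypothetical, and `path/to/` is a placeholder for the directory that holds the CSV file.

```yaml
# Pass the query through unchanged to each provider
prompts:
  - '{{query}}'

# Hypothetical file name: one custom Python provider per retrieval method
providers:
  - file://my_retrieval_provider.py

# Placeholder path: point this at retrieval_dataset.csv
tests: file://path/to/retrieval_dataset.csv

outputPath: ../data/retrieval_results.json
```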

### Retrieval Evaluations

- Prompts
    - Promptfoo enables you to import prompts in many different formats. You can read more about this [here](https://www.promptfoo.dev/docs/configuration/parameters).
    - In our case, we skip providing a new prompt each time, and merely pass through the `{{query}}` to each retrieval 'provider' for evaluation
- Providers
    - Instead of using a standard LLM provider, we wrote a custom provider for each retrieval method in `guide.ipynb`.
- Tests
    - We will use the same data that was used in `guide.ipynb`. We split it into `end_to_end_dataset.csv` and `retrieval_dataset.csv` and added an `__expected` column to each dataset which allows us to automatically run assertions for each row
    - You can find our retrieval evaluation logic in `eval_end_to_end.py`
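
The provider and test pieces above can be sketched as follows, using Promptfoo's Python hooks (`call_api` for a custom provider, `get_assert` for an assertion). This is a minimal sketch, not the code in this directory: word overlap over a toy corpus is swapped in for real vector search, and `DOCS`, `retrieve`, the `correct_chunks` column, and the pass rule (recall of 1.0) are all hypothetical.

```python
import json

# Hypothetical toy corpus standing in for the real vector database
DOCS = {
    "chunk-a": "streaming responses from the messages api",
    "chunk-b": "embeddings for semantic search",
    "chunk-c": "rate limits and retries",
}


def retrieve(query, k=2):
    """Hypothetical retriever: top-k chunk IDs by word overlap with the query."""
    words = set(query.lower().split())
    scores = {cid: len(words & set(text.split())) for cid, text in DOCS.items()}
    ranked = sorted(scores, key=scores.get, reverse=True)
    # Drop chunks that share no words with the query
    return [cid for cid in ranked[:k] if scores[cid] > 0]


def call_api(prompt, options, context):
    """Custom provider: the prompt is just the rendered {{query}}."""
    return {"output": json.dumps(retrieve(prompt))}


def get_assert(output, context):
    """Assertion: compare retrieved IDs with the row's ground truth."""
    retrieved = set(json.loads(output) if isinstance(output, str) else output)
    # Assumption: a `correct_chunks` column holds a JSON list of chunk IDs
    expected = set(json.loads(context["vars"]["correct_chunks"]))
    hits = len(retrieved & expected)
    precision = hits / len(retrieved) if retrieved else 0.0
    recall = hits / len(expected) if expected else 0.0
    return {
        "pass": recall == 1.0,  # Hypothetical pass rule
        "score": recall,
        "reason": f"precision={precision:.2f}, recall={recall:.2f}",
    }
```

In practice the provider and the assertion would live in separate files, with each row's `__expected` cell pointing at the assertion file.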

### End-to-End Evaluations

- Prompts
    - Promptfoo enables you to import prompts in many different formats. You can read more about this [here](https://www.promptfoo.dev/docs/configuration/parameters).
    - Our end-to-end evaluation config has 3 prompts, each corresponding to a method used in `guide.ipynb`.
        - The functions are identical to those in `guide.ipynb`, except that they return the prompt instead of calling the Claude API. Promptfoo then handles calling the API and storing the results.
        - You can read more about prompt functions [here](https://www.promptfoo.dev/docs/configuration/parameters#prompt-functions). Using Python lets us reuse the `VectorDB` class needed for RAG, which is defined in `vectordb.py`.
- Providers
    - Promptfoo can connect to LLMs from many different platforms (see [here for more](https://www.promptfoo.dev/docs/providers)). In `guide.ipynb` we used Claude Haiku with default sampling settings. Here we use Promptfoo to experiment with different models.
- Tests
    - We use the same data as `guide.ipynb`. We split it into `end_to_end_dataset.csv` and `retrieval_dataset.csv` and added an `__expected` column to each dataset, which lets Promptfoo run assertions automatically for each row.
    - Promptfoo has a wide array of built-in tests, which are listed [here](https://www.promptfoo.dev/docs/configuration/expected-outputs/deterministic).
    - You can find the test logic for the retrieval system in `eval_retrieval.py` and the test logic for the end-to-end system in `eval_end_to_end.py`.
- Output
    - We define the path for the output file. Promptfoo can output results in many formats ([see here](https://www.promptfoo.dev/docs/configuration/parameters/#output-file)). Alternatively, you can use Promptfoo's web UI ([see here](https://www.promptfoo.dev/docs/usage/web-ui)).
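
To illustrate the prompt functions described above, here is a minimal sketch of one that retrieves context and returns the prompt without calling the model. It assumes each dataset row has a `query` column. `ToyDB`, its `search` method, `build_rag_prompt`, and the prompt wording are hypothetical stand-ins, not the interface of the `VectorDB` class in `vectordb.py`.

```python
class ToyDB:
    """Hypothetical stand-in for VectorDB that ranks documents by word overlap."""

    def __init__(self, docs):
        self.docs = docs

    def search(self, query, k=1):
        words = set(query.lower().split())
        ranked = sorted(
            self.docs,
            key=lambda doc: len(words & set(doc.lower().split())),
            reverse=True,
        )
        return ranked[:k]


# Hypothetical documents
db = ToyDB(["embeddings power semantic search", "retries handle rate limits"])


def build_rag_prompt(context):
    """Hypothetical prompt function: returns the prompt, makes no API call."""
    # Assumption: the dataset column is named `query`
    query = context["vars"]["query"]
    documents = "\n".join(db.search(query))
    return (
        "Answer the question using only these documents.\n"
        f"<documents>\n{documents}\n</documents>\n"
        f"<question>{query}</question>"
    )
```

Because the function only returns text, Promptfoo can send the same prompt to every configured model, which keeps the comparison between models consistent.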


### Run the eval

To get started with Promptfoo, open your terminal and navigate to this directory (`./evaluation`).

Before running the evaluation, you must define the following environment variables:

`export ANTHROPIC_API_KEY=YOUR_API_KEY`  
`export VOYAGE_API_KEY=YOUR_API_KEY`
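
To catch a missing key before starting a run, a small check like this sketch can be run from the same terminal session. `missing_env_vars` is a hypothetical helper, and it only checks that each variable is set and non-empty, not that the key is valid.

```python
import os

REQUIRED_VARS = ("ANTHROPIC_API_KEY", "VOYAGE_API_KEY")


def missing_env_vars(env=None):
    """Hypothetical helper: return required variables that are unset or empty."""
    env = os.environ if env is None else env
    return [name for name in REQUIRED_VARS if not env.get(name)]


if __name__ == "__main__":
    missing = missing_env_vars()
    print("Missing: " + ", ".join(missing) if missing else "All keys are set")
```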

From the `evaluation` directory, run one of the following commands.  

- To evaluate end-to-end system performance: `npx promptfoo@latest eval -c promptfooconfig_end_to_end.yaml --output ../data/end_to_end_results.json`

- To evaluate the retrieval system performance in isolation: `npx promptfoo@latest eval -c promptfooconfig_retrieval.yaml --output ../data/retrieval_results.json`
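
The two commands above differ only in the evaluation name, so they can be scripted. This minimal sketch assumes it is run from the `evaluation` directory with `npx` on your `PATH`; `build_command` and `run_eval` are hypothetical helpers. Running the file only prints the commands.

```python
import shlex
import subprocess


def build_command(name):
    """Hypothetical helper: build the eval command for the given evaluation name."""
    return [
        "npx", "promptfoo@latest", "eval",
        "-c", f"promptfooconfig_{name}.yaml",
        "--output", f"../data/{name}_results.json",
    ]


def run_eval(name):
    """Hypothetical helper: run one evaluation and return its exit code."""
    # Assumption: the working directory is `evaluation` and npx is on PATH
    return subprocess.run(build_command(name)).returncode


if __name__ == "__main__":
    for name in ("retrieval", "end_to_end"):
        print(shlex.join(build_command(name)))
```

Call `run_eval("retrieval")` or `run_eval("end_to_end")` to start an evaluation.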

When the evaluation is complete, the terminal prints the results for each row in the dataset. You can also run `npx promptfoo@latest view` to browse the outputs in the Promptfoo web UI.